# INC-2101: cart p99 latency (2026-02-11)

Root cause: commit 5d0c7aa, a refactor that moved a batched `cart_items` query inside a per-cart loop. One query per request became one query per item.
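
A minimal sketch of that before/after shape, not the code from 5d0c7aa. Only `cart_items` and `cart_id` come from the incident; SQLite, the `sku` column, the sample rows, and the function names are assumptions.

```python
import sqlite3

# Assumed schema and sample rows, for illustration only.
conn = sqlite3.connect(":memory:")
conn.execute("CREATE TABLE cart_items (cart_id INTEGER, sku TEXT)")
conn.executemany(
    "INSERT INTO cart_items VALUES (?, ?)",
    [(1, "a"), (1, "b"), (2, "c"), (3, "d")],
)
conn.commit()


def load_batched(conn, cart_ids):
    """Hypothetical pre-refactor shape: one query covers every cart."""
    items = {cart_id: [] for cart_id in cart_ids}
    marks = ", ".join("?" for _ in cart_ids)
    sql = f"SELECT cart_id, sku FROM cart_items WHERE cart_id IN ({marks}) ORDER BY sku"
    for cart_id, sku in conn.execute(sql, cart_ids):
        items[cart_id].append(sku)
    return items


def load_in_loop(conn, cart_ids):
    """Hypothetical post-refactor shape: one query per loop iteration."""
    items = {}
    for cart_id in cart_ids:
        sql = "SELECT sku FROM cart_items WHERE cart_id = ? ORDER BY sku"
        items[cart_id] = [sku for (sku,) in conn.execute(sql, (cart_id,))]
    return items


def count_queries(loader, cart_ids):
    """Run a loader and return how many statements SQLite executed."""
    statements = []
    conn.set_trace_callback(statements.append)
    loader(conn, cart_ids)
    conn.set_trace_callback(None)
    return len(statements)


print(count_queries(load_batched, [1, 2, 3]))  # 1
print(count_queries(load_in_loop, [1, 2, 3]))  # 3
```

Both loaders return the same data, so a test that only checks results would pass on either one; only the query count differs.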

How we spotted it: starting at the deploy timestamp, the same `SELECT ... WHERE cart_id = ?` line repeated 10 to 20 times per request ID.
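
One way to automate that check is sketched here: count identical statements per request. The `<request id> <statement>` line format, the sample lines, and the function name are assumptions; the threshold of 10 borrows the low end of the observed range.

```python
from collections import Counter


def repeated_queries(lines, threshold=10):
    """Hypothetical helper: (request, statement) pairs seen >= threshold times."""
    counts = Counter()
    for line in lines:
        # Assumed format: request id, one space, then the parameterized SQL.
        request_id, _, statement = line.strip().partition(" ")
        counts[(request_id, statement)] += 1
    return {key: n for key, n in counts.items() if n >= threshold}


# Made-up sample lines: req-1 runs the query once, req-2 runs it 12 times.
query = "SELECT sku FROM cart_items WHERE cart_id = ?"
sample = [f"req-1 {query}"] + [f"req-2 {query}"] * 12

for (request_id, statement), n in repeated_queries(sample).items():
    print(request_id, n)  # req-2 12
```

This only groups correctly if statements are recorded with `?` placeholders; statements with literal values inlined would need normalizing first.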

Fix: reverted the commit. Recovery took four minutes.

Follow-up that never shipped: a query-count regression test in CI for the checkout and cart handlers (owner: storefront). Still open as of April.
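
A rough sketch of what such a test could look like, assuming SQLite as a stand-in database. The `max_queries` helper, the `cart_handler` function, the schema, and the budget of one query are all hypothetical.

```python
import sqlite3
from contextlib import contextmanager


@contextmanager
def max_queries(conn, limit):
    """Hypothetical helper: fail if the block runs more than `limit` statements."""
    statements = []
    conn.set_trace_callback(statements.append)
    try:
        yield
    finally:
        conn.set_trace_callback(None)
    if len(statements) > limit:
        raise AssertionError(f"{len(statements)} queries, budget is {limit}")


def cart_handler(conn, cart_ids):
    """Hypothetical stand-in for the real handler: a single batched query."""
    marks = ", ".join("?" for _ in cart_ids)
    sql = f"SELECT cart_id, sku FROM cart_items WHERE cart_id IN ({marks})"
    return conn.execute(sql, cart_ids).fetchall()


def make_db(cart_ids):
    """Assumed schema, seeded with one item per cart."""
    conn = sqlite3.connect(":memory:")
    conn.execute("CREATE TABLE cart_items (cart_id INTEGER, sku TEXT)")
    conn.executemany(
        "INSERT INTO cart_items VALUES (?, ?)",
        [(cart_id, "sku") for cart_id in cart_ids],
    )
    conn.commit()
    return conn


def test_cart_handler_query_count():
    cart_ids = list(range(20))  # many carts, so a looped query exceeds the budget
    conn = make_db(cart_ids)
    with max_queries(conn, limit=1):
        rows = cart_handler(conn, cart_ids)
    assert len(rows) == 20


test_cart_handler_query_count()
```

The fixture needs more than one cart: with a single cart, the batched and looped versions both issue one query and the regression goes unnoticed.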
