# INC-2190: inventory p99 latency (2026-03-03)

Root cause: a Redis restart during maintenance emptied the SKU availability cache. Every lookup then fell through to the ledger aggregate on db-inventory, which takes 200 to 500ms uncached.
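
A minimal sketch of that fall-through, assuming the service reads cache-aside (check the cache, query the database on a miss, store the result). The class, its method names, and the `(sku, delta)` ledger shape are hypothetical, and a dict stands in for Redis.

```python
class AvailabilityLookup:
    """Hypothetical cache-aside reader, not the real service code."""

    def __init__(self, ledger):
        self.ledger = ledger  # assumed shape: list of (sku, quantity delta)
        self.cache = {}  # stand-in for Redis
        self.db_queries = 0  # counts trips to the slow path

    def available(self, sku):
        if sku in self.cache:
            return self.cache[sku]  # fast path: no database work
        # Slow path: aggregate the ledger, then store the result.
        self.db_queries += 1
        total = sum(delta for s, delta in self.ledger if s == sku)
        self.cache[sku] = total
        return total

    def restart_cache(self):
        self.cache.clear()  # models a restart that loses every key


lookup = AvailabilityLookup([("A", 10), ("A", -3), ("B", 5)])
lookup.available("A")  # miss, fills the cache
lookup.available("A")  # hit
lookup.restart_cache()
lookup.available("A")  # miss again: same answer, slow path
print(lookup.db_queries)  # 2
```

Under this assumption a miss still returns the right number, and each miss writes its key back, which would let the cache refill from normal traffic.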

How we spotted it: `cache_hit` log lines dropped to zero, and `sku_stock` queries went from almost none to about 1/s, with every request now hitting the database.
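
One way to check for both signals together, as a rough sketch. The `HH:MM:SS message` log format, the function name, the sample lines, and the threshold of 30 queries per minute (half of 1/s) are all assumptions; only `cache_hit` and `sku_stock` come from the incident.

```python
from collections import Counter


def cold_cache_minutes(lines, min_queries=30):
    """Hypothetical helper: minutes with no cache hits but steady queries."""
    hits, queries = Counter(), Counter()
    for line in lines:
        minute = line[:5]  # assumed format: "HH:MM:SS message"
        if "cache_hit" in line:
            hits[minute] += 1
        elif "sku_stock" in line:
            queries[minute] += 1
    # Require both signals, so an idle minute with no traffic is not flagged.
    return sorted(
        m for m, n in queries.items() if n >= min_queries and hits[m] == 0
    )


# Made-up sample lines: one warm minute, then one cold minute at 1 query/s.
warm = [f"10:00:{s:02d} cache_hit" for s in range(60)]
cold = [f"10:01:{s:02d} query sku_stock" for s in range(60)]
print(cold_cache_minutes(warm + cold))  # ['10:01']
```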

Fix: the cache refilled on its own in about six minutes.

Lesson: SKU availability is only fast because of the cache. Anything that bypasses it turns a 40ms endpoint into a 500ms one. No errors, just slow, so it is easy to miss.
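
A back-of-the-envelope sketch of why p99 moves before the average does. It assumes a simplified two-value model (every hit takes 40ms, every miss takes 500ms), a sample of 1000 requests, and the nearest-rank percentile; the function name is hypothetical.

```python
import math


def latency_summary(misses, total=1000, hit_ms=40, miss_ms=500):
    """Hypothetical two-value model: return (mean, p99) in milliseconds."""
    samples = sorted([hit_ms] * (total - misses) + [miss_ms] * misses)
    rank = math.ceil(total * 99 / 100)  # nearest-rank p99, 1-indexed
    return sum(samples) / total, samples[rank - 1]


print(latency_summary(0))     # (40.0, 40)
print(latency_summary(10))    # (44.6, 40)
print(latency_summary(20))    # (49.2, 500)
print(latency_summary(1000))  # (500.0, 500)
```

In this model, p99 jumps to the uncached latency as soon as more than 1% of requests miss, while the mean at a 2% miss rate is still under 50ms.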
