# Known noise

Things that look alarming in the log but are not the cause of anything:

- auth: `upstream identity-provider timeout` for a minute or two, a few times a week. `idp.internal` blips, the circuit breaker opens and then closes, and logins recover on their own. Does not page. Ignore unless it lasts more than five minutes.
- `GC pause` warnings under 400ms on any service. Normal.
- `healthcheck OK` debug lines. They add log volume and nothing else.
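
A minimal sketch of the three rules above as a filter, to make the thresholds exact. The function name and its parameters are the example's own. The caller has already worked out whether the line is a warning or a debug line, how long a GC pause lasted, and how long the timeouts have been going on.

```python
from typing import Optional


def is_known_noise(service: str, message: str,
                   is_warning: bool = False, is_debug: bool = False,
                   gc_pause_ms: Optional[float] = None,
                   streak_seconds: float = 0.0) -> bool:
    """Hypothetical helper: True if a log line matches a known-noise rule.

    streak_seconds is how long this message has been repeating.
    gc_pause_ms is the pause duration, if the line has one.
    """
    # auth IdP timeouts: noise unless they last more than five minutes.
    if service == "auth" and "upstream identity-provider timeout" in message:
        return streak_seconds <= 5 * 60

    # GC pause warnings on any service: noise only when strictly under 400ms.
    if is_warning and "GC pause" in message and gc_pause_ms is not None:
        return gc_pause_ms < 400

    # Healthcheck debug lines are always noise; anything else is kept.
    return is_debug and "healthcheck OK" in message
```

Anything the rules do not match returns `False`, including a `GC pause` line whose duration is not given, so unfamiliar lines stay visible.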
