# Postmortem conventions

- Blameless. Name the commit, never the person. Write "commit a1b2c3d", not an author name or email.
- Times are UTC, written HH:MM:SS.
- One incident per root cause. If two pages (pager alerts) share a root cause, write them up as one incident and list the second page as a symptom.
- Every action item has an owner team and a priority.
- If a follow-up from an earlier postmortem would have prevented this incident, say so and link the earlier incident.
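
Some of these rules can be checked mechanically. A minimal sketch, assuming the draft is already split into body text, timeline timestamps, and action items. The names `ActionItem` and `check_postmortem`, the field names, the 24-hour clock, and the sample values are all assumptions.

```python
import re
from dataclasses import dataclass

# Assumption: HH:MM:SS means a zero-padded 24-hour clock.
TIME_RE = re.compile(r"(?:[01][0-9]|2[0-3]):[0-5][0-9]:[0-5][0-9]")
# Rough email pattern: catches addresses, not bare author names.
EMAIL_RE = re.compile(r"[\w.+-]+@[\w-]+(?:\.[\w-]+)+")


@dataclass
class ActionItem:  # hypothetical shape
    summary: str
    owner_team: str
    priority: str


def check_postmortem(body, times, actions):  # hypothetical helper
    """Return a list of convention violations; empty means none were found."""
    problems = []
    # Blameless: no email addresses in the write-up.
    for email in EMAIL_RE.findall(body):
        problems.append(f"email in body: {email}")
    # Checks the format only; it cannot tell whether a time is really UTC.
    for t in times:
        if not TIME_RE.fullmatch(t):
            problems.append(f"time not HH:MM:SS: {t}")
    # Every action item needs both an owner team and a priority.
    for item in actions:
        if not item.owner_team.strip():
            problems.append(f"no owner team: {item.summary}")
        if not item.priority.strip():
            problems.append(f"no priority: {item.summary}")
    return problems


# Hypothetical draft with one bad timestamp and one unowned action item.
problems = check_postmortem(
    "Rolled back commit a1b2c3d.",
    ["14:03:09", "2:03 PM"],
    [ActionItem("Add alert", "", "P1")],
)
for problem in problems:
    print(problem)
# time not HH:MM:SS: 2:03 PM
# no owner team: Add alert
```

Author names, shared root causes, and links to earlier incidents need judgment, so the sketch leaves them to the writer and reviewer.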
