# Service map

| Service | Team | Database | Other dependencies |
|---|---|---|---|
| checkout | payments | db-primary | stripe-api |
| cart | storefront | db-primary | none |
| inventory | supply | db-inventory | redis cache in front of SKU lookups |
| auth | identity | none | idp.internal |

checkout and cart share db-primary, so heavy load from one of them degrades the other. A page on cart with no cart deploy is very often checkout's problem, and a page on checkout with no checkout deploy is very often cart's. Check `db-primary` metrics before blaming the paged service.

inventory has its own database. Nothing else reads db-inventory.
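
The shared-database rule can be sketched as a lookup over the table, turning a page on a service with no deploy into an ordered list of places to check. This is a minimal sketch: the service and database names come from the table, while `db_neighbors` and `check_order` are hypothetical names.

```python
# Database per service, copied from the table. None means no database.
DATABASE = {
    "checkout": "db-primary",
    "cart": "db-primary",
    "inventory": "db-inventory",
    "auth": None,
}


def db_neighbors(service):
    """Hypothetical helper: other services on the same database."""
    db = DATABASE[service]
    if db is None:
        return []
    return sorted(s for s, d in DATABASE.items() if d == db and s != service)


def check_order(paged):
    """Hypothetical helper: what to check, in order, for a page on `paged`.

    Covers the case where `paged` had no deploy.
    """
    neighbors = db_neighbors(paged)
    if not neighbors:
        # No shared database, so no neighbor can be the cause through it.
        return [paged]
    db = DATABASE[paged]
    # No deploy on the paged service: check the database, then its neighbors.
    return [db] + neighbors + [paged]


print(check_order("cart"))       # ['db-primary', 'checkout', 'cart']
print(check_order("inventory"))  # ['inventory']
```

The sketch only models database sharing. It ignores the "Other dependencies" column, so stripe-api, the redis cache, and idp.internal still need a separate look.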
